How can I create and manage projects?

Projects are available to all users, including those with free Claude accounts. Free users can create a maximum of five projects.

This article describes classic projects. On Team and Enterprise plans where an owner turned on the new version of projects (beta), you can create either kind. Learn more about the new version of projects.

How to create a project

  1. Hover over the left side of your account and click “Projects,” or navigate directly to this section: claude.ai/projects.

  2. Click "+ New Project" in the upper right corner.

  3. Give your project a name and description (note that Claude will not have access to these details). If you see Project coordinator, turn it off to create a classic project.

  4. If you are on a Team or Enterprise plan, choose the visibility settings:

    • Keep it private: Only you and members you invite can view or use this project.

    • Share with your broader organization: Everyone in your organization can view and use this project (where enabled by administrators).

  5. If you're on an Enterprise plan and your organization requires project tags, set a value for each required tag. See Track spend by cost code with project tags. Tag names and values are visible to all users in your organization, so keep sensitive information out of them.
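
The plan rules for creating a project can be summarized as a short checklist. This is a minimal sketch, not a Claude API: the function, its parameters, the plan strings, and the "cost_code" tag name are all hypothetical.

```python
FREE_PROJECT_LIMIT = 5  # Free accounts can create at most five projects.


def creation_problems(plan, existing_projects, visibility="private",
                      org_sharing_enabled=True, required_tags=(), tags=None):
    """Hypothetical helper: list reasons a new project could be blocked."""
    tags = tags or {}
    problems = []

    if plan == "free" and existing_projects >= FREE_PROJECT_LIMIT:
        problems.append("free plan limit reached")

    # Organization-wide visibility needs a Team or Enterprise plan,
    # and administrators must have enabled it.
    if visibility == "organization":
        if plan not in ("team", "enterprise") or not org_sharing_enabled:
            problems.append("organization visibility unavailable")

    # Enterprise organizations can require a value for specific tags.
    if plan == "enterprise":
        for name in required_tags:
            if not tags.get(name):
                problems.append(f"missing tag: {name}")

    return problems


# "cost_code" is a hypothetical tag name used only for illustration.
print(creation_problems("enterprise", 12, required_tags=["cost_code"]))
# ['missing tag: cost_code']
```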

Once your project is set up, you can start chats with Claude inside it. Claude Duet can also work with your projects, and you can choose which ones it sees, but it can't message classic projects. Learn more about using Claude Duet with your projects.

Add content to project knowledge

You'll find the project knowledge base on the right side of your project's main page. Claude uses anything you upload here across all of your chats within that project.

Add content to your project knowledge base

  1. Click on the "+" button to add content to the project.

  2. Upload relevant documents, text files, or code snippets.

  3. Claude will process this information and use it as context in your chats within the project.

  4. On paid Claude plans, Claude automatically enables RAG (retrieval-augmented generation) mode to expand your project's capacity when your project knowledge approaches the context window limit.

Add project instructions to your project knowledge base

  1. Click on "Set project instructions."

  2. Describe how you'd like Claude to behave and respond, then click "Save instructions."

  3. Claude will use these instructions for all the chats within the project.

Note: Context is not shared across chats within a project unless the information is added to the project knowledge base.
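
One way to picture what a single project chat draws on is the sketch below. It is a simplified model rather than how Claude is implemented: the Project class, the context_for function, and the sample values are hypothetical, and memory and RAG mode are left out.

```python
from dataclasses import dataclass, field


@dataclass
class Project:
    """Hypothetical model of a project, for illustration only."""
    name: str
    description: str
    instructions: str = ""
    knowledge: list = field(default_factory=list)
    chats: dict = field(default_factory=dict)  # chat id -> list of messages


def context_for(project, chat_id):
    """Return what one chat can draw on (memory is not modeled here)."""
    return {
        # Instructions and knowledge apply to every chat in the project.
        "instructions": project.instructions,
        "knowledge": list(project.knowledge),
        # Only this chat's own messages are included. The project name,
        # description, and other chats are left out.
        "messages": list(project.chats.get(chat_id, [])),
    }


# Hypothetical sample data.
project = Project(
    name="Launch plan",
    description="Planning workspace",
    instructions="Answer in short bullet points.",
    knowledge=["style-guide.txt"],
    chats={"a": ["The deadline is Friday."], "b": ["Draft the agenda."]},
)
print(context_for(project, "b")["messages"])  # ['Draft the agenda.']
```

In this model, chat "b" never sees the deadline mentioned in chat "a" unless you add it to the project knowledge.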


Share projects

If you're on a Team or Enterprise plan, you can share projects with other users in your organization, unless your admin has turned off project sharing. See If you can't share projects for what to expect. The new version of projects (beta) can't be shared.

To share a project

  1. Open the project you want to share.

  2. Click the "Share project" button to the right of the project name.

  3. Add individual members using their name or email address, or copy and paste a list of email addresses for bulk sharing.

  4. Select the appropriate permission level for each member:

    • Can view: Members can see project contents, knowledge, and instructions, and chat within the project, but cannot edit it.

    • Can edit: Members can modify project instructions and knowledge, update member settings, add project tags on Enterprise plans, and actively contribute to the project.

  5. Click "Share" to send invitations.

Manage shared project access

  • To change permissions: Open the sharing menu and select a new role for the member.

  • To view who has access: The sharing menu shows all current members and their permission levels.

  • To remove access: The project creator can click on the member's current role and select "Remove access."
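
The permission levels can be read as nested sets of actions. This is a rough sketch rather than Claude's actual access control: the role, plan, and action names are hypothetical, and it assumes that "Can edit" includes everything in "Can view" and that the creator can do everything an editor can.

```python
# Hypothetical action names, for illustration only.
CAN_VIEW = {"view_contents", "chat"}
# Assumption: "Can edit" includes every "Can view" action.
CAN_EDIT = CAN_VIEW | {"edit_instructions", "edit_knowledge",
                       "update_member_settings", "remove_access"}


def allowed_actions(role, plan):
    """Return the set of actions a role can take on a shared project."""
    if role == "can_view":
        return set(CAN_VIEW)
    if role not in ("can_edit", "creator"):
        raise ValueError(f"unknown role: {role}")

    # Assumption: the creator has at least the same rights as an editor.
    actions = set(CAN_EDIT)
    if plan == "enterprise":
        actions.add("add_tags")  # Project tags apply to Enterprise plans.
    return actions


print("add_tags" in allowed_actions("can_edit", "team"))  # False
```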

Find shared projects

Your Projects page has three tabs: "Your projects," "Organization," and "Shared with you." "Your projects" lists the projects you created, "Organization" lists projects that other members have shared with your organization, and "Shared with you" lists projects that other members have shared with you. If you can't find a project, check all three tabs.


Pin projects for quick access

Pinning a project gives you quick access to it from your projects and chats list, which appears when you hover over the left side of your account. You can pin a project from two places:

From the “Projects” page

  1. Locate the project on the “Projects” page.

  2. Click on the three dots ("..." button) in the upper right corner of the project.

  3. Select "Pin" from the menu that appears.

From the project

  1. Open the relevant project.

  2. Click on the pin icon in the upper right corner.

  3. The project will now appear in your pinned items in the left side panel of your account.


How to move chats into projects

To move a standalone chat into a project, click the three-dot menu "···" next to the chat name, then select "Add to project."

Browse or search for the correct project in the Move chat modal that appears, then click on it to move the chat.

You can also remove chats from projects, or move them between projects, using the same menu within the chat.


Manage Claude’s memory in projects

Memory is on by default for Free, Pro, Max, and Ultra plans on the web, Claude Desktop, and Claude Mobile. On Team and Enterprise plans, owners control whether memory is available.

Each project has its own memory. While working in a project, Claude uses the project's memory alongside your memory from chats outside of projects, but not memory from other projects. New memory is saved to the project, and if you have memory turned on, Claude can reference it in chats outside of projects too. To keep a project's memory separate, turn off "Use account memory" under Memory on the project's page.

You can turn memory off for a single chat, inside or outside a project, by turning off "Memory" in the "+" menu before you send your first message. A project chat started this way doesn't use or add to the project's memory.
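
The way these memory settings interact for a project chat can be sketched as a small decision function. It is an illustration, not Claude's implementation: the function, parameter, and label names are hypothetical, and it assumes that turning off "Use account memory" separates the project's memory in both directions.

```python
def project_chat_memory(chat_memory_on=True, use_account_memory=True):
    """Hypothetical model of memory for one chat inside a project."""
    if not chat_memory_on:
        # "Memory" was turned off in the "+" menu before the first message.
        return {"reads": set(), "saves_to": None, "visible_outside": False}

    # Memory from other projects is never included.
    reads = {"this_project"}
    if use_account_memory:
        reads.add("chats_outside_projects")

    return {
        "reads": reads,
        "saves_to": "this_project",  # New memory is saved to the project.
        # Assumption: turning off "Use account memory" also keeps the
        # project's memory out of chats outside of projects.
        "visible_outside": use_account_memory,
    }


print(project_chat_memory(use_account_memory=False)["reads"])
# {'this_project'}
```

Note that the per-chat "Memory" switch is checked first, so in this model it overrides the project-level setting for that chat.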

Refer to our article on chat search and memory for more information: What is Claude’s memory?


How to archive projects

Archiving helps you organize your projects and declutter your project list. It's most useful for completed or inactive projects that you may need to reference later.

Important: Archiving a project doesn't reset its sharing permissions or remove members. All members, permission levels, and project knowledge are preserved, and everything is restored exactly as it was when you unarchive the project. To revoke someone's access, remove them in the project's sharing settings.

Here's what you need to know about archiving:

  • Archived projects will appear at the bottom of your main projects list.

  • You can still access conversations from archived projects.

  • You can't delete an archived project at this time; you must unarchive it first.

To archive a project, follow these steps

  1. Navigate to the project you want to archive.

  2. Click on the three dots ("..." button) in the upper right corner.

  3. Select the archive option from the menu that appears, then confirm that you want to archive the project.

How to access archived projects

You can open an archived project from the archived projects tab on the Projects page.

How to unarchive a project

There are two ways to make an archived project active again:

From the archived projects tab

  1. Locate the archived project.

  2. Click on the three dots ("..." button) in the upper right corner.

  3. Select "Unarchive" from the menu that appears.

From the project

  1. Navigate to the archived project.

  2. Click on the three dots ("..." button) in the upper right corner.

  3. Select the unarchive option from the menu that appears, then confirm that you want to unarchive the project.


Delete projects

Important: Deleting a project is permanent. You can't restore a deleted project or its chats, files, and instructions. If you might need the project again, archive it instead. An archived project can't be deleted; unarchive it first to see the delete option. If you upgraded a project, keep the original: deleting it permanently deletes its chats, which also disappear from the new project.

From the “Projects” page

  1. Locate the project on the Projects page.

  2. Click on the three dots ("..." button) in the upper right corner of the project.

  3. Select "Delete" from the menu that appears.

  4. Confirm deletion in the pop-up by clicking "Yes, delete."

From the project

  1. Navigate to the project.

  2. Click on the three dots ("..." button) next to the pin.

  3. Select "Delete."

  4. Confirm deletion in the pop-up by clicking "Yes, delete."
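
Taken together, archiving, unarchiving, and deleting behave like a small state machine. The sketch below is only a model of those rules, not a Claude API: the state names, action names, and apply_action function are hypothetical.

```python
# Hypothetical state and action names, for illustration only.
TRANSITIONS = {
    ("active", "archive"): "archived",
    ("archived", "unarchive"): "active",
    ("active", "delete"): "deleted",
    # No ("archived", "delete") entry: unarchive the project first.
    # No entry starts from "deleted": deletion is permanent.
}


def apply_action(state, action):
    """Return the next state, or raise if the action isn't available."""
    try:
        return TRANSITIONS[(state, action)]
    except KeyError:
        raise ValueError(f"can't {action} a project that is {state}") from None


# Deleting an archived project takes two steps.
state = "archived"
for action in ("unarchive", "delete"):
    state = apply_action(state, action)
print(state)  # deleted
```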
