Manage project visibility and sharing

Project visibility and sharing features are available to users on Team or Enterprise plans. This article assumes that public projects and project sharing are enabled for your organization. Admins can turn either off. For more information, see Control project sharing for your organization. This article covers classic projects. Projects in the new version (beta) are private to the user who creates them and can't be shared.

Sharing a project with a group requires an Enterprise plan and is currently in beta.

Understand the two project visibility options

When creating a project on a Team or Enterprise plan, you can choose between two initial visibility options:

  • Public: Everyone in your organization can view and use the project.

  • Private: Only invited members can view and use the project.

What are public projects?

If you share a project with the rest of your organization when you create it, any other member can find it by browsing or searching the Organization tab in the Projects section, and can use it to start a chat. Even if a project is public, your chats within it stay private and inaccessible to other members of your organization unless you manually share them.

Can I change a project from public to private?

Yes, you can switch a project you created as public to private at any time. Open the project and click the “Share” button to the right of the project name.

Click “Everyone at [your organization]” under General access and select “Only people invited” to change the project from public to private.

What are private projects?

Choosing “Only people invited” keeps your project private, so by default you are the only user with access. All content within the project (chats, project knowledge, and artifacts) remains inaccessible to other members unless they are explicitly invited.

Can I change a project from private to public?

Yes, you can switch a project you created as private to public at any time. Open the project and click the “Share” button to the right of the project name.

Click “Only people invited” under General access and select “Everyone at [your organization]” to change the project from private to public.
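
The two visibility options can be pictured as a simple access check. This is a minimal sketch, not a product API: the Project class, its fields, and the user names are hypothetical, and it assumes invited members keep their access when you switch between public and private.

```python
from dataclasses import dataclass, field


@dataclass
class Project:
    """Hypothetical model of project visibility, not a product API."""

    owner: str
    org_members: set[str]
    public: bool = False  # True means "Everyone at [your organization]"
    invited: set[str] = field(default_factory=set)

    def can_open(self, user: str) -> bool:
        # Assumption: the creator and invited members have access either way.
        if user == self.owner or user in self.invited:
            return True
        # A public project is open to organization members only.
        return self.public and user in self.org_members


project = Project(owner="ana", org_members={"ana", "ben", "chloe"}, invited={"ben"})
print(project.can_open("chloe"))     # False: private and not invited
project.public = True                # switch General access to everyone
print(project.can_open("chloe"))     # True
print(project.can_open("outsider"))  # False: not in the organization
```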

Add and remove access to private projects

To add members to a private project

  1. Click the "Share" button to the right of the project name.

  2. In the window that appears, add people from your organization by name or email address. On Enterprise plans, you can also add a group if its visibility settings allow project sharing. Groups appear in the results with a group icon and the label Group.

  3. Select the appropriate permission level:

    • Can view: Members can see project contents, knowledge, and instructions, and chat within the project, but cannot edit it.

    • Can edit: Members can modify project instructions and knowledge, update member settings, add project tags on Enterprise plans, and actively contribute to the project. Tag names and values are visible to all users in your organization, so keep sensitive information out of them.

This shares the project and its knowledge base with the member, but your chats remain private unless you choose to share them.
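
The difference between the two permission levels can be sketched as sets of actions. The action names and the allowed_actions function are hypothetical labels for illustration, and the sketch assumes "Can edit" includes everything "Can view" allows.

```python
# Hypothetical action names that summarize the two permission levels.
VIEW_ACTIONS = {"see_contents", "see_knowledge", "see_instructions", "chat"}
EDIT_ACTIONS = {"edit_instructions", "edit_knowledge", "update_members"}


def allowed_actions(level: str, plan: str) -> set[str]:
    """Return the actions a member can take at a given permission level."""
    if level == "Can view":
        return set(VIEW_ACTIONS)
    if level == "Can edit":
        # Assumption: editors can also do everything viewers can.
        actions = VIEW_ACTIONS | EDIT_ACTIONS
        if plan == "Enterprise":
            actions.add("add_tags")  # project tags are an Enterprise feature
        return actions
    raise ValueError(f"unknown permission level: {level}")


print("chat" in allowed_actions("Can view", "Team"))            # True
print("add_tags" in allowed_actions("Can edit", "Team"))        # False
print("add_tags" in allowed_actions("Can edit", "Enterprise"))  # True
```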

To remove members from a private project

  1. A project member with "Can edit" permissions can open the project's "Share" menu.

  2. Click on the role to the right of the member's name.

  3. Select "Remove access."

  4. After being removed, they will no longer be able to access this project or its content.

Add members in bulk

To add multiple users at once, click "Share" and paste a list of email addresses into the "Add people or groups" field.
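
If your addresses come from a spreadsheet or a mail client, it can help to clean them up before pasting. This is a minimal sketch: the clean_email_list helper and the example addresses are hypothetical, and the pattern is a loose match rather than full address validation.

```python
import re

# Loose pattern for common addresses; it does not validate every legal form.
EMAIL_PATTERN = re.compile(r"[\w.+-]+@[\w-]+(?:\.[\w-]+)+")


def clean_email_list(raw: str) -> list[str]:
    """Hypothetical helper: extract addresses, lowercase them, drop repeats."""
    addresses = (match.lower() for match in EMAIL_PATTERN.findall(raw))
    # dict.fromkeys removes duplicates while keeping the original order.
    return list(dict.fromkeys(addresses))


raw = "Ana <ana@example.com>; ben@example.com\nANA@example.com"
print(clean_email_list(raw))  # ['ana@example.com', 'ben@example.com']
```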

Share a project with a group

Sharing a project with a group is currently in beta for Enterprise plans.

On Enterprise plans, you can share a project with a group instead of adding each member individually. Access follows group membership, so members who join the group later get access automatically, and members who leave lose it.

Before you can share with a group, an admin needs to turn on "Share resources with this group" in the group's visibility settings. See Manage groups and group spend limits on Enterprise plans.

  1. Click the "Share" button to the right of the project name.

  2. Type the group name in the Add people or groups field.

  3. Select the group from the results.

  4. Select "Can view" or "Can edit."

  5. Click "Share."

A few things to know:

  • A newly visible group can take a few minutes to appear in the picker.

  • Access changes can take up to five minutes to apply.

  • Group members only get access if they're also members of the organization the project belongs to. A group can span child organizations, but a shared project stays scoped to its own organization.

  • Once a project is shared with a group, every member of that group can open it, even if the group isn't visible to their organization. Visibility controls who can find a group in the picker, not who can reach a project that's already shared.

  • If a member leaves a group, they lose access to projects shared through it unless they have access another way.

  • Deleting a group removes its access to any projects shared with it.
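
The group rules above can be sketched as one access check for a private project. All names here (SharedProject, has_access, the users, and the group) are hypothetical, and the sketch ignores the delay of up to five minutes before access changes apply.

```python
from dataclasses import dataclass, field


@dataclass
class SharedProject:
    """Hypothetical model of a private project, not a product API."""

    org_members: set[str]  # members of the organization that owns the project
    direct: set[str] = field(default_factory=set)         # added individually
    shared_groups: set[str] = field(default_factory=set)  # group names


def has_access(user: str, project: SharedProject, groups: dict[str, set[str]]) -> bool:
    # A shared project stays scoped to its own organization.
    if user not in project.org_members:
        return False
    if user in project.direct:
        return True
    # Current membership decides access; a deleted group counts as empty.
    return any(user in groups.get(name, set()) for name in project.shared_groups)


groups = {"design": {"ana", "ben", "dev"}}  # dev is in another child organization
project = SharedProject({"ana", "ben"}, direct={"ana"}, shared_groups={"design"})

print(has_access("ben", project, groups))  # True: through the group
print(has_access("dev", project, groups))  # False: outside the organization
groups["design"].discard("ben")
print(has_access("ben", project, groups))  # False: left the group
del groups["design"]
print(has_access("ana", project, groups))  # True: still added individually
```

Group visibility never appears in the check, because it only controls who can find a group in the picker.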

Email notifications

When someone shares a project with you, you'll receive an email about the newly shared project and your permission level.

“Shared with you” tab

Projects shared with you appear in the "Shared with you" tab in the Projects section, making it easy to find collaborative work.

What happens when archiving a shared project?

Archiving a project doesn't reset its sharing permissions or remove members. All members, permission levels, and project knowledge are preserved, and unarchiving restores the project exactly as it was. To revoke someone's access, remove them in the project's sharing settings before or after archiving.
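
One way to picture this is that archiving changes a single flag and leaves members and knowledge alone. The sketch below is illustrative only: the Project class, the helper functions, and the sample values are hypothetical.

```python
from dataclasses import dataclass, replace


@dataclass(frozen=True)
class Project:
    """Hypothetical model of an archivable project, not a product API."""

    members: dict[str, str]  # user name -> permission level
    knowledge: tuple[str, ...]
    archived: bool = False


def set_archived(project: Project, archived: bool) -> Project:
    # Only the flag changes; members and knowledge carry over.
    return replace(project, archived=archived)


def remove_member(project: Project, user: str) -> Project:
    # Revoking access is a separate action, whether or not the project is archived.
    remaining = {name: level for name, level in project.members.items() if name != user}
    return replace(project, members=remaining)


original = Project({"ana": "Can edit", "ben": "Can view"}, ("brief.txt",))
archived = set_archived(original, True)
print(set_archived(archived, False) == original)  # True
print(remove_member(archived, "ben").members)     # {'ana': 'Can edit'}
```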

If you can't share projects

Owners can turn off project sharing for your organization. On Enterprise plans, they can also turn it off for specific roles. When sharing is off for you:

  • You can still open a project's “Share” menu, but you'll see "Project sharing is turned off by your administrator." You can't add new users or groups.

  • You can still change or remove existing access.

  • Projects that are already shared stay shared, and users who already have access keep it.

  • If sharing is off for your whole organization, public projects become private, so people who only had access because a project was public lose it. These projects stay private even if your admin turns sharing back on.

Contact your admin if you need to share a project.
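
The effect of turning sharing off for a whole organization can be sketched as follows. The classes, methods, and user names are hypothetical, and the sketch leaves out the role-level setting on Enterprise plans.

```python
from dataclasses import dataclass, field


@dataclass
class Project:
    """Hypothetical model, not a product API."""

    public: bool
    members: dict[str, str] = field(default_factory=dict)  # user -> level


@dataclass
class Organization:
    projects: list[Project]
    sharing_enabled: bool = True

    def set_sharing(self, enabled: bool) -> None:
        self.sharing_enabled = enabled
        if not enabled:
            # Public projects become private; nothing reverses this on re-enable.
            for project in self.projects:
                project.public = False

    def set_access(self, project: Project, user: str, level: str) -> None:
        # With sharing off, existing access can change but new users are blocked.
        if not self.sharing_enabled and user not in project.members:
            raise PermissionError("Project sharing is turned off by your administrator.")
        project.members[user] = level


project = Project(public=True, members={"ana": "Can edit"})
org = Organization([project])
org.set_sharing(False)
org.set_access(project, "ana", "Can view")  # allowed: ana already has access
org.set_sharing(True)
print(project.public)   # False
print(project.members)  # {'ana': 'Can view'}
```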

Share and unshare chats

Chats within a project are not shared by default.

To share a chat

  1. Click the "Share" button in the upper right corner of your chat.

  2. Click the "Share" button in the pop-up to create a shareable link.

The shared link points to a snapshot of the chat, which includes all messages and artifacts from before you shared it. Messages sent after sharing remain private by default, but you can update the snapshot to include them.

To update a shared chat

  1. Open the "Share" menu.

  2. Click "Update" next to "New messages since last shared" to add those messages to the shared snapshot.

To unshare a chat

  1. Navigate to the "Share" menu.

  2. Click the visibility dropdown.

  3. Change the chat from "Shared" to "Private" to disable the direct link.
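
Sharing, updating, and unsharing can be sketched as operations on a copy of the chat. This is a minimal model of the behavior, not a product API: the Chat class and its method names are hypothetical.

```python
from dataclasses import dataclass, field
from typing import Optional


@dataclass
class Chat:
    """Hypothetical model of a chat and its shared snapshot."""

    messages: list[str] = field(default_factory=list)
    snapshot: Optional[list[str]] = None  # None means the chat is private

    def share(self) -> None:
        # Copy the list so later messages stay out of the snapshot.
        self.snapshot = list(self.messages)

    def update(self) -> None:
        if self.snapshot is None:
            raise ValueError("only a shared chat can be updated")
        self.snapshot = list(self.messages)

    def unshare(self) -> None:
        self.snapshot = None  # the direct link no longer shows anything


chat = Chat(["first"])
chat.share()
chat.messages.append("second")
print(chat.snapshot)  # ['first']
chat.update()
print(chat.snapshot)  # ['first', 'second']
chat.unshare()
print(chat.snapshot)  # None
```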
